<!-- Copyright 2026 Anthropic PBC -->
<!-- SPDX-License-Identifier: Apache-2.0 -->

# Verifiable React

A small Vite + React todo app built around one idea: **every piece of the app
should be trivially verifiable by an AI agent at runtime**, not just by a human
reading code or a test suite running offline.

The underlying principle is that verification is *runtime observation at the
surface*: you run the thing, drive it, and read what it actually shows. Tests
and typechecks are CI's job; a verifier's job is to confirm that the real
artifact behaves correctly. This app bakes that philosophy into its architecture.

```sh
bun install
bun run dev          # app on http://localhost:5199
                     # dashboard on http://localhost:5199/verify
bun run verify       # run the full verification matrix headlessly (vitest + jsdom)
bun run typecheck
```

## The six ideas

### 1. The DOM is the machine-readable surface

Every component emits `data-verify-*` attributes describing its state:

```html
<section data-verify-unit="TodoApp" data-verify-total="3"
         data-verify-done="1" data-verify-active="2" data-verify-filter="all">
```

Verifiers and agents read **the DOM contract**, not React internals. That keeps
the surface stable across refactors: you can rewrite the internals freely as
long as the contract holds. See `src/verify/core/contract.ts` and the
`verifyAttrs()` helper.
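
A minimal sketch of how such a helper could turn state into attributes. The
name `toVerifyAttrs` and its signature are hypothetical; the real
`verifyAttrs()` may take different arguments.

```typescript
// Hypothetical helper: name and signature are assumptions, not the real
// verifyAttrs() from src/verify/core/contract.ts.
function toVerifyAttrs(
  unit: string,
  state: Record<string, string | number | boolean>,
): Record<string, string> {
  const attrs: Record<string, string> = {};
  for (const [key, value] of Object.entries(state)) {
    // DOM attributes are strings, so every value is serialized.
    attrs[`data-verify-${key}`] = String(value);
  }
  // Written last so a state key named "unit" cannot overwrite the identity.
  attrs["data-verify-unit"] = unit;
  return attrs;
}
```

A component would spread the result onto its root element, for example
`<section {...toVerifyAttrs("TodoApp", { total: 3, done: 1, active: 2, filter: "all" })}>`.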

### 2. Verifiable units declare fixtures + invariants

Each component or feature registers a **VerifiableUnit** (`src/verify/specs/`):

- a **Zod schema** for its props
- **fixtures**: named, reproducible render configurations (with optional
  imperative `act()` steps to drive interaction)
- **invariants**: predicates that must hold over the mounted DOM

Fixtures marked `probe: true` are adversarial edge cases. A unit with zero probe
fixtures has only replayed the happy path.

### 3. Isolated render targets: `/verify/:unit/:fixture`

Every unit × fixture pair gets a deep-linkable route that mounts *only that
unit* in a known state, with no app shell. Append `?chrome=0` for a clean
screenshot. An agent (or Playwright) navigates to the route, observes the page,
and reads the result.
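
Because the route is derived from two ids, a client can build it mechanically.
A small sketch, where `verifyUrl` and its `chrome` option are hypothetical
names and not part of this repo:

```typescript
// Hypothetical client-side helper for /verify/:unit/:fixture links.
function verifyUrl(
  base: string,
  unit: string,
  fixture: string,
  options: { chrome?: boolean } = {},
): string {
  // Encode each segment so an id cannot add extra path components.
  const path = `/verify/${encodeURIComponent(unit)}/${encodeURIComponent(fixture)}`;
  const url = new URL(path, base);
  // Only an explicit `false` asks for the clean-screenshot variant.
  if (options.chrome === false) url.searchParams.set("chrome", "0");
  return url.toString();
}

const screenshotUrl = verifyUrl("http://localhost:5199", "TodoStats", "inconsistent-counts", {
  chrome: false,
});
// http://localhost:5199/verify/TodoStats/inconsistent-counts?chrome=0
```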

### 4. Pluggable verifiers

Verifiers (`src/verify/verifiers/`) are independent of components. Each one
inspects a mounted unit and returns structured `Check`s:

| verifier | checks |
|---|---|
| `schema` | props match the Zod schema |
| `invariants` | the unit's declared predicates hold |
| `dom-contract` | `data-verify-*` attributes are present and self-identifying |
| `a11y` | buttons named, inputs labeled, images have alt |

Adding a new kind of verification (visual diff, perf budget, i18n) takes two
steps: add a file and register it. No component changes are needed.

### 5. `window.__verify`: the agent handle

A structured, versioned API for machine consumers:

```js
__verify.manifest()       // every unit × fixture × verifier
__verify.current()        // structured result for what's mounted
await __verify.runAll()   // run the full matrix, return results
```

The dashboard at `/verify` is just a human rendering of the same data. Agent and
human see the same truth.

### 6. One verdict taxonomy, three consumers

Verdicts are `PASS | FAIL | BLOCKED | SKIP`; individual checks are
`ok ✅ | fail ❌ | warn ⚠️ | probe 🔍`. The same `runFixture()` code path is
called by:

- the **dashboard** ("Run all" button → verdict grid)
- the **agent** (`window.__verify.runAll()`)
- **CI** (`bun run verify` → vitest matrix)

`BLOCKED` (couldn't observe) is deliberately distinct from `FAIL` (observed and
wrong). When in doubt, the runner reports `FAIL`: a false PASS ships bugs, while
a false FAIL costs one more look.

## File layout

```
src/
  features/todos/          the actual app (emits data-verify-* contracts)
  verify/
    core/
      types.ts             VerifiableUnit, Fixture, Invariant, Verifier, Verdict
      contract.ts          data-verify-* helpers
      registry.ts          central unit & verifier registry
      runner.ts            mount → act → verify → verdict
    verifiers/             pluggable: schema, invariants, dom-contract, a11y
    specs/                 one .verify.ts per unit (the central /verify dir)
    harness/
      handle.ts            window.__verify
      Dashboard.tsx        /verify
      UnitPage.tsx         /verify/:unit/:fixture
      Report.tsx           structured result rendering
    matrix.test.ts         the CI path: run every unit×fixture, assert verdicts
```

## Try it with an agent

1. `bun run dev`
2. Tell an AI agent (or Playwright): "Open `/verify`, run
   `window.__verify.manifest()`, pick a unit, navigate to its route, and
   confirm `window.__verify.current().verdict === 'PASS'`."
3. Break something (e.g. remove `data-verify-total` from `TodoApp.tsx`) and
   watch the `dom-contract` and `counts-add-up` checks fail with a precise
   diagnosis in all three places: the dashboard, `bun run verify`, and
   `window.__verify`.
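
The navigate-and-confirm part of step 2 can be scripted. A minimal sketch:
`PageLike` and `confirmPass` are hypothetical names, and the polling limits are
arbitrary; Playwright's `page.goto()` and `page.evaluate()` should fit the
interface.

```typescript
// Hypothetical slice of a browser automation page.
interface PageLike {
  goto(url: string): Promise<unknown>;
  evaluate(expression: string): Promise<unknown>;
}

// Resolves to true only when the mounted fixture reports PASS.
async function confirmPass(
  page: PageLike,
  base: string,
  unit: string,
  fixture: string,
  attempts = 20,
): Promise<boolean> {
  await page.goto(`${base}/verify/${encodeURIComponent(unit)}/${encodeURIComponent(fixture)}`);
  for (let i = 0; i < attempts; i++) {
    const verdict = await page.evaluate("window.__verify?.current()?.verdict");
    if (typeof verdict === "string") return verdict === "PASS";
    await new Promise<void>((resolve) => setTimeout(resolve, 100));
  }
  throw new Error(`no verdict observed for ${unit}/${fixture}`);
}
```

Running out of attempts throws instead of returning `false`, which keeps
"couldn't observe" separate from "observed and wrong".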

## Things deliberately demonstrated

- `TodoStats/inconsistent-counts` is a **probe that is DESIGNED to fail**. It
  proves the framework catches lies instead of only confirming truths.
- `todos.feature/whitespace-submit` submits whitespace through the real form and
  asserts the count didn't change: a behavioral probe at the feature surface.
- `matrix.test.ts` requires every unit to have at least one probe fixture, so
  you can't ship a unit that only tests the happy path.
